# Contributing Guidelines

Thank you for your interest in contributing to the Computer Use Demo quickstart! This document outlines the process and guidelines for contributing to this project.

## Code of Conduct

Please be respectful and constructive in all interactions. We aim to maintain a welcoming and inclusive environment for all contributors.

## Contribution Policy

- Bug fixes and documentation updates that address correctness issues are always welcome.
- Feature additions, refactors, and documentation updates beyond the scope of correctness (major changes) are accepted at the sole discretion of the maintainers. Each major change must be submitted in a separate pull request. We assess new features against the following criteria:
  - Adherence to coding standards
  - Ease of use as a reference implementation
  - User experience
  - Applicability to a wide audience of developers
  - Minimization of third-party dependencies
  - No promotion of a product or service

Please open a GitHub issue if you need clarification on this policy or want to discuss a new feature.

## Development Setup

1. Create and activate a Python virtual environment:

   ```bash
   python -m venv .venv
   source .venv/bin/activate  # On Unix
   # or
   .venv\Scripts\activate  # On Windows
   ```

2. Install development dependencies:

   ```bash
   pip install -r dev-requirements.txt
   ```

3. Install pre-commit hooks:

   ```bash
   pre-commit install
   ```

## Development Process

1. Fork the repository and create a branch for your changes
2. Make your changes following our coding standards
3. Submit a pull request with a clear description of the changes

## Coding Standards

- Use clear, descriptive variable and function names
- Follow PEP 8 style guidelines for Python code
- Keep functions focused and single-purpose
- Avoid inline comments; code should be self-documenting
- Use type hints for all Python functions
- Use dataclasses for structured data (see `tools/base.py` for examples)
- All tools must inherit from `BaseAnthropicTool` and implement its required methods (`__call__` and `to_params`)
- Use abstract base classes (ABC) for defining interfaces
- Handle errors using the `ToolError` and `ToolFailure` classes

## Code Quality Tools

We use several tools to maintain code quality:

- **Ruff**: For linting and formatting
  - Run `ruff check .` for linting
  - Run `ruff format .` for formatting
  - See `ruff.toml` for enabled rules
- **Pyright**: For type checking
  - Configuration in `pyproject.toml`
- **Pre-commit**: For automated checks before commits

## Testing

- Add tests for new functionality in the `tests/` directory
- Follow existing test patterns (see `tests/tools/` for examples)
- Use pytest fixtures where appropriate
- Run tests with:
  ```bash
  pytest
  ```
- Tests must pass in async mode (configured in `pyproject.toml`)
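
A test that follows these guidelines might look like the sketch here, which uses pytest's built-in `tmp_path` fixture and `async def` test functions. It assumes the async mode in `pyproject.toml` is pytest-asyncio's `asyncio_mode = "auto"`, which runs async tests without a marker. `read_first_line` is a hypothetical function standing in for the code under test.

```python
import asyncio
from pathlib import Path


# Hypothetical code under test; a real test would import it from the project.
async def read_first_line(path: Path) -> str:
    """Return the first line of a text file without blocking the event loop."""
    text = await asyncio.to_thread(path.read_text)
    return text.splitlines()[0] if text else ""


# Assumption: asyncio_mode = "auto" lets pytest run these async tests unmarked.
async def test_read_first_line(tmp_path: Path) -> None:
    sample = tmp_path / "sample.txt"
    sample.write_text("first\nsecond\n")
    assert await read_first_line(sample) == "first"


async def test_read_first_line_of_empty_file(tmp_path: Path) -> None:
    empty = tmp_path / "empty.txt"
    empty.write_text("")
    assert await read_first_line(empty) == ""
```

If the project uses pytest-asyncio's strict mode instead, each async test would also need the `@pytest.mark.asyncio` decorator.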

## Commit Guidelines

- All commits MUST be signed (use `git commit -S`)
- Write clear, descriptive commit messages
- Use the present tense ("Add feature", not "Added feature")
- Reference issue numbers when applicable

## Pull Request Process

1. Update documentation as needed
2. Add tests for new functionality
3. Ensure all checks pass:
   - All tests pass
   - Ruff linting passes
   - Type checking passes
   - Pre-commit hooks pass
4. Request review from maintainers
5. Address review feedback
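
The checks in step 3 can be run locally before you request review. The sketch here is one way to do that, not a script shipped with this repository: `CHECKS` and `run_checks` are hypothetical names, and it assumes `pytest`, `ruff`, `pyright`, and `pre-commit` are on your `PATH` and are invoked with these arguments.

```python
import shutil
import subprocess

# Assumption: these commands correspond to the four checks in step 3.
CHECKS: dict[str, list[str]] = {
    "tests": ["pytest"],
    "lint": ["ruff", "check", "."],
    "types": ["pyright"],
    "pre-commit": ["pre-commit", "run", "--all-files"],
}


# Hypothetical helper: a missing executable counts as a failed check.
def run_checks(checks: dict[str, list[str]]) -> list[str]:
    """Run every check and return the names of those that failed."""
    failed: list[str] = []
    for name, command in checks.items():
        if shutil.which(command[0]) is None:
            failed.append(name)
        elif subprocess.run(command, check=False).returncode != 0:
            failed.append(name)
    return failed
```

Calling `run_checks(CHECKS)` from the project directory with the virtual environment active runs all four checks even if an earlier one fails; an empty list means everything passed.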

## Tool Development

When creating new tools:

1. Inherit from `BaseAnthropicTool`
2. Implement `__call__` and `to_params` methods
3. Use appropriate result types (`ToolResult`, `CLIResult`, or `ToolFailure`)
4. Add comprehensive tests
5. Document parameters and return types

## Documentation

- Keep `README.md` up to date
- Document new features and changes
- Use clear, concise language
- Include docstrings for all public classes and methods
- Use concise, single-line docstrings for simple functions
- For complex functions, include:
  - A brief description
  - Parameters, if not obvious
  - Return value, if not obvious
  - Any important notes about behavior
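
To illustrate the two docstring lengths, here is a short sketch with a simple function and a more complex one. Both functions are hypothetical, and the Google-style `Args`/`Returns`/`Note` sections are an assumption, since this guide does not prescribe a specific docstring format.

```python
# Hypothetical simple function: a single-line docstring is enough.
def is_blank(line: str) -> bool:
    """Return True if the line is empty or contains only whitespace."""
    return not line.strip()


# Hypothetical complex function; the Google-style sections are an assumption.
def truncate_output(text: str, max_length: int, marker: str = "...") -> str:
    """Shorten text so that it fits within max_length characters.

    Args:
        max_length: Non-negative limit on the result, including the marker.
        marker: Suffix appended to show that the text was cut.

    Returns:
        The original text if it already fits, otherwise a shortened copy.

    Note:
        The marker is omitted when max_length leaves no room for any text
        alongside it.
    """
    if len(text) <= max_length:
        return text
    if max_length <= len(marker):
        return text[:max_length]
    return text[: max_length - len(marker)] + marker
```

The second docstring skips `text` because its meaning is obvious from the name and type hint, and it calls out the edge case a caller would not guess from the signature.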

## Questions?

If you have questions, please open an issue for discussion.
