# Anthropic Computer Use Demo

> [!NOTE]
> The demo now defaults to Claude Opus 4.8 (`claude-opus-4-8`), the latest model, with adaptive thinking: the model decides how much to reason, steered by a selectable effort level. Claude Opus 4.7, Opus 4.6, and Sonnet 4.6 are also supported with adaptive thinking. Older models (Claude Opus 4.5, Sonnet 4.5, Sonnet 4, Opus 4, and Haiku 4.5) continue to work with extended thinking and the `str_replace_based_edit_tool`.

> [!CAUTION]
> Computer use is a beta feature. Please be aware that it poses unique risks that are distinct from those of standard API features or chat interfaces. These risks are heightened when computer use interacts with the internet. To minimize risks, consider taking precautions such as:
>
> 1. Use a dedicated virtual machine or container with minimal privileges to prevent direct system attacks or accidents.
> 2. Avoid giving the model access to sensitive data, such as account login information, to prevent information theft.
> 3. Limit internet access to an allowlist of domains to reduce exposure to malicious content.
> 4. Ask a human to confirm decisions that may result in meaningful real-world consequences, as well as any tasks requiring affirmative consent, such as accepting cookies, executing financial transactions, or agreeing to terms of service.
>
> In some circumstances, Claude will follow commands found in content even if they conflict with the user's instructions. For example, instructions on webpages or in images may override user instructions or cause Claude to make mistakes. We suggest isolating Claude from sensitive data and actions to reduce the risks of prompt injection.
>
> Finally, please inform end users of relevant risks and obtain their consent prior to enabling computer use in your own products.
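
The domain allowlist precaution can be sketched as a hostname check. This is a minimal illustration rather than part of the demo; `ALLOWED_DOMAINS`, its entries, and `is_allowed` are hypothetical names.

```python
from urllib.parse import urlparse

# Hypothetical allowlist; replace with the domains your task actually needs.
ALLOWED_DOMAINS = {"example.com", "docs.claude.com"}


def is_allowed(url: str, allowed: set = ALLOWED_DOMAINS) -> bool:
    """Hypothetical helper: True if the URL's host is an allowed domain or a subdomain of one."""
    # hostname is lowercased and excludes any port or user:password@ prefix.
    host = (urlparse(url).hostname or "").rstrip(".")
    # Match on a dot boundary so "notexample.com" does not pass as "example.com".
    return any(host == d or host.endswith("." + d) for d in allowed)
```

A check like this only covers URLs that pass through it, so the same rule is best enforced at the network layer (for example, in a proxy or firewall around the container).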

This repository helps you get started with computer use on Claude, with reference implementations of:

- Build files to create a Docker container with all necessary dependencies
- A computer use agent loop using the Claude API, Bedrock, or Vertex to access Claude Opus 4.8, Claude Opus 4.7, Claude Opus 4.6, Claude Sonnet 4.6, Claude Opus 4.5, Claude Sonnet 4.5, Claude Sonnet 4, Claude Opus 4, Claude Haiku 4.5, Claude 3.7 Sonnet, and Claude 3.5 Sonnet models
- Anthropic-defined computer use tools
- A Streamlit app for interacting with the agent loop

> [!TIP]
> **Looking for production-readiness patterns?** This demo is a deliberately minimal, containerized reference: it shows the essential agent loop running against a Linux desktop in Docker with X11 + VNC. For common patterns that make computer-use agents more reliable and cost-effective (explicit tool definitions, image sizing and pruning, prompt caching, server-side compaction, batched tool calls, a sandboxed shell, and trajectory recording), see the [Computer Use Best Practices](../computer-use-best-practices) quickstart. It runs natively on macOS (no container) and pairs with Anthropic's [computer-use best-practices guide](https://claude.com/blog/best-practices-for-computer-and-browser-use-with-claude).

Please use [this form](https://forms.gle/BT1hpBrqDPDUrCqo7) to provide feedback on the quality of the model responses, the API itself, or the documentation. We cannot wait to hear from you!

> [!IMPORTANT]
> The Beta API used in this reference implementation is subject to change. Please refer to the [API release notes](https://docs.claude.com/en/release-notes/api) for the most up-to-date information.

> [!IMPORTANT]
> The components are weakly separated: the agent loop runs in the container being controlled by Claude, can only be used by one session at a time, and must be restarted or reset between sessions if necessary.

## Tool versions

The demo supports every dated version of the Anthropic-defined computer use tools, selectable in the app's sidebar. The sidebar defaults to the version matching the selected model.

The most recent shape, `computer_toolset_20260801`, declares the computer tool as a *toolset*: a single nameless entry in `tools[]` that defines one member tool per computer action. The model then calls each action as its own tool: `tool_use.name` is the member name (`left_click`, `screenshot`, ...), the block carries `toolset_name: "computer"`, and the input is that action's parameters with no `action` discriminator. Every `tool_result` answering a member call carries the same `toolset_name`. Member calls in a turn run sequentially and stop on the first failure. The toolset requires no `anthropic-beta` header.

Earlier dated versions of the tool (API types `computer_20241022` through `computer_20251124`, the sidebar's `computer_use_*` entries) keep the single `computer` tool with an `action` parameter and their respective beta headers. A model supports either the toolset or the earlier dated versions it was trained with; check the [computer use documentation](https://docs.claude.com/en/docs/agents-and-tools/computer-use) for each model's supported versions.
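
A minimal sketch of how an agent loop might handle both shapes, assuming `tool_use` blocks are plain dictionaries. The names `action_of`, `run_calls`, and `execute` are hypothetical. Toolset member calls stop on the first failure, and skipped calls are still answered with an error result; the demo's own loop may differ.

```python
from typing import Any, Callable


def action_of(block: dict) -> tuple:
    """Hypothetical helper: normalize a tool_use block to (action, parameters)."""
    params = dict(block["input"])
    if block.get("toolset_name") == "computer":
        # Toolset shape: the member name is the action.
        return block["name"], params
    # Earlier versions: one `computer` tool with an `action` parameter.
    return params.pop("action"), params


def run_calls(blocks: list, execute: Callable[[str, dict], Any]) -> list:
    """Hypothetical helper: run calls in order; member calls stop at the first failure."""
    results = []
    failed = False
    for block in blocks:
        result = {"type": "tool_result", "tool_use_id": block["id"]}
        if "toolset_name" in block:
            # Member-call results echo the toolset name.
            result["toolset_name"] = block["toolset_name"]
        if failed:
            # Skipped calls are still answered, marked as errors.
            result.update(is_error=True, content="Not executed: an earlier computer action in this turn failed.")
        else:
            try:
                result["content"] = execute(*action_of(block))
            except Exception as exc:
                failed = block.get("toolset_name") == "computer"
                result.update(is_error=True, content=str(exc))
        results.append(result)
    return results
```

Normalizing both shapes to an `(action, parameters)` pair keeps the code that drives the desktop independent of the selected tool version.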

## Quickstart: running the Docker container

### Claude API

> [!TIP]
> You can find your API key in the [Claude Console](https://console.anthropic.com/).

```bash
export ANTHROPIC_API_KEY=%your_api_key%
docker run \
    -e ANTHROPIC_API_KEY=$ANTHROPIC_API_KEY \
    -v $HOME/.anthropic:/home/computeruse/.anthropic \
    -p 5900:5900 \
    -p 8501:8501 \
    -p 6080:6080 \
    -p 8080:8080 \
    -it ghcr.io/anthropics/anthropic-quickstarts:computer-use-demo-latest
```

Once the container is running, see the [Accessing the demo app](#accessing-the-demo-app) section below for instructions on how to connect to the interface.

### Bedrock

> [!TIP]
> To use Claude 3.7 Sonnet on Bedrock, you first need to [request model access](https://docs.aws.amazon.com/bedrock/latest/userguide/model-access-modify.html).

You'll need to pass in AWS credentials with appropriate permissions to use Claude on Bedrock.
You have a few options for authenticating with Bedrock. See the [boto3 documentation](https://boto3.amazonaws.com/v1/documentation/api/latest/guide/credentials.html#environment-variables) for more details and options.

#### Option 1: (suggested) Use the host's AWS credentials file and AWS profile

```bash
export AWS_PROFILE=<your_aws_profile>
docker run \
    -e API_PROVIDER=bedrock \
    -e AWS_PROFILE=$AWS_PROFILE \
    -e AWS_REGION=us-west-2 \
    -v $HOME/.aws:/home/computeruse/.aws \
    -v $HOME/.anthropic:/home/computeruse/.anthropic \
    -p 5900:5900 \
    -p 8501:8501 \
    -p 6080:6080 \
    -p 8080:8080 \
    -it ghcr.io/anthropics/anthropic-quickstarts:computer-use-demo-latest
```

Once the container is running, see the [Accessing the demo app](#accessing-the-demo-app) section below for instructions on how to connect to the interface.

#### Option 2: Use an access key and secret

```bash
export AWS_ACCESS_KEY_ID=%your_aws_access_key%
export AWS_SECRET_ACCESS_KEY=%your_aws_secret_access_key%
export AWS_SESSION_TOKEN=%your_aws_session_token%
docker run \
    -e API_PROVIDER=bedrock \
    -e AWS_ACCESS_KEY_ID=$AWS_ACCESS_KEY_ID \
    -e AWS_SECRET_ACCESS_KEY=$AWS_SECRET_ACCESS_KEY \
    -e AWS_SESSION_TOKEN=$AWS_SESSION_TOKEN \
    -e AWS_REGION=us-west-2 \
    -v $HOME/.anthropic:/home/computeruse/.anthropic \
    -p 5900:5900 \
    -p 8501:8501 \
    -p 6080:6080 \
    -p 8080:8080 \
    -it ghcr.io/anthropics/anthropic-quickstarts:computer-use-demo-latest
```

Once the container is running, see the [Accessing the demo app](#accessing-the-demo-app) section below for instructions on how to connect to the interface.
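
If you script the launch, it can help to validate the credentials first. The sketch below uses a hypothetical `aws_env_flags` helper and treats `AWS_SESSION_TOKEN` as optional, since AWS only issues one for temporary credentials.

```python
import os
from typing import Mapping

REQUIRED = ("AWS_ACCESS_KEY_ID", "AWS_SECRET_ACCESS_KEY")
OPTIONAL = ("AWS_SESSION_TOKEN",)  # only present for temporary credentials


def aws_env_flags(env: Mapping[str, str] = os.environ) -> list:
    """Hypothetical helper: build `docker run` flags for the AWS variables that are set."""
    missing = [name for name in REQUIRED if not env.get(name)]
    if missing:
        raise ValueError(f"Missing AWS credentials: {', '.join(missing)}")
    flags = []
    for name in REQUIRED + OPTIONAL:
        if env.get(name):
            # `-e NAME` with no value makes Docker copy it from the host environment.
            flags += ["-e", name]
    return flags
```

Passing `-e NAME` without a value also keeps the secret itself out of the `docker run` arguments.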

### Vertex

You'll need to pass in Google Cloud credentials with appropriate permissions to use Claude on Vertex.

```bash
docker build . -t computer-use-demo
gcloud auth application-default login
export VERTEX_REGION=%your_vertex_region%
export VERTEX_PROJECT_ID=%your_vertex_project_id%
docker run \
    -e API_PROVIDER=vertex \
    -e CLOUD_ML_REGION=$VERTEX_REGION \
    -e ANTHROPIC_VERTEX_PROJECT_ID=$VERTEX_PROJECT_ID \
    -v $HOME/.config/gcloud/application_default_credentials.json:/home/computeruse/.config/gcloud/application_default_credentials.json \
    -p 5900:5900 \
    -p 8501:8501 \
    -p 6080:6080 \
    -p 8080:8080 \
    -it computer-use-demo
```

Once the container is running, see the [Accessing the demo app](#accessing-the-demo-app) section below for instructions on how to connect to the interface.

This example authenticates with Vertex using Google Cloud Application Default Credentials.
You can also set `GOOGLE_APPLICATION_CREDENTIALS` to use an arbitrary credential file; see the [Google Cloud Authentication documentation](https://cloud.google.com/docs/authentication/application-default-credentials#GAC) for more details.
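
Because the agent loop runs inside the container, the file has to be mounted and the variable has to point at the path inside the container. A minimal sketch of the extra `docker run` flags, where `gcp_credential_flags` and the container path are hypothetical:

```python
from pathlib import Path

# Hypothetical location inside the container; any path readable there should work.
CONTAINER_PATH = "/home/computeruse/.config/gcloud/credentials.json"


def gcp_credential_flags(host_file: str) -> list:
    """Hypothetical helper: mount a credential file and point the variable at it."""
    # Resolve to an absolute host path for the bind mount.
    source = Path(host_file).expanduser().resolve()
    return [
        "-v", f"{source}:{CONTAINER_PATH}:ro",  # read-only bind mount
        "-e", f"GOOGLE_APPLICATION_CREDENTIALS={CONTAINER_PATH}",
    ]
```

These flags would replace the `application_default_credentials.json` mount in the Vertex command.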

### Accessing the demo app

Once the container is running, open your browser to [http://localhost:8080](http://localhost:8080) to access the combined interface that includes both the agent chat and desktop view.

The container stores settings like the API key and custom system prompt in `~/.anthropic/`. Mount this directory to persist these settings between container runs.

Alternative access points:

- Streamlit interface only: [http://localhost:8501](http://localhost:8501)
- Desktop view only: [http://localhost:6080/vnc.html](http://localhost:6080/vnc.html)
- Direct VNC connection: `vnc://localhost:5900` (for VNC clients)
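
If a page does not load, a quick TCP check can show which of the published ports accept connections. This is a sketch that assumes the default port mappings on `localhost`; `is_listening` is a hypothetical helper.

```python
import socket

PORTS = {
    8080: "combined interface",
    8501: "Streamlit interface",
    6080: "desktop view",
    5900: "direct VNC",
}


def is_listening(port: int, host: str = "localhost", timeout: float = 1.0) -> bool:
    """Hypothetical helper: True if a TCP connection to host:port succeeds."""
    try:
        with socket.create_connection((host, port), timeout=timeout):
            return True
    except OSError:  # covers refused connections and timeouts
        return False


if __name__ == "__main__":
    for port, label in PORTS.items():
        print(f"{port} ({label}): {'open' if is_listening(port) else 'closed'}")
```

An open port only shows that something accepted the connection, not that the service behind it has finished starting.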

## Screen size

Use the `WIDTH` and `HEIGHT` environment variables to set the screen size in pixels. For example:

```bash
docker run \
    -e ANTHROPIC_API_KEY=$ANTHROPIC_API_KEY \
    -v $HOME/.anthropic:/home/computeruse/.anthropic \
    -p 5900:5900 \
    -p 8501:8501 \
    -p 6080:6080 \
    -p 8080:8080 \
    -e WIDTH=1920 \
    -e HEIGHT=1080 \
    -it ghcr.io/anthropics/anthropic-quickstarts:computer-use-demo-latest
```

To avoid issues related to [image resizing](https://docs.claude.com/en/docs/build-with-claude/vision#evaluate-image-size), we recommend against sending screenshots at resolutions above [XGA/WXGA](https://en.wikipedia.org/wiki/Display_resolution_standards#XGA).
Relying on the API's image resizing results in lower model accuracy and slower performance than implementing scaling directly in your tools. The `computer` tool implementation in this project demonstrates how to scale both images and coordinates from higher resolutions down to the suggested ones.
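
One way to pick a screenshot size is to choose the suggested resolution with the closest aspect ratio and shrink the screen to fit inside it. This sketch assumes the 1280x800 variant of WXGA, and `screenshot_size` is a hypothetical helper, not the project's own scaling logic.

```python
# Assumption: WXGA here means the 1280x800 variant.
TARGETS = [(1024, 768), (1280, 800)]  # XGA, WXGA


def screenshot_size(width: int, height: int) -> tuple:
    """Hypothetical helper: size to downscale a screenshot to before sending it."""
    ratio = width / height
    # Pick the target whose aspect ratio is closest to the screen's.
    target_w, target_h = min(TARGETS, key=lambda t: abs(t[0] / t[1] - ratio))
    # Preserve the aspect ratio and never upscale.
    scale = min(1.0, target_w / width, target_h / height)
    return round(width * scale), round(height * scale)


print(screenshot_size(1920, 1080))  # (1280, 720)
```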

When implementing computer use yourself, we recommend using XGA resolution (1024x768):

- For higher resolutions: Scale the image down to XGA and let the model interact with this scaled version, then map the coordinates back to the original resolution proportionally.
- For lower resolutions or smaller devices (e.g., mobile devices): Add black padding around the display area until it reaches 1024x768.
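
Both cases can be sketched as one layout calculation plus an inverse mapping for the model's coordinates. The helpers `xga_layout` and `model_to_screen` are hypothetical. Centering the image, padding the leftover area after an aspect-preserving downscale, and clamping clicks that land in the padding are assumptions.

```python
XGA_W, XGA_H = 1024, 768


def xga_layout(width: int, height: int) -> tuple:
    """Hypothetical helper: return (scale, left padding, top padding) on an XGA canvas."""
    # Downscale larger screens; smaller screens keep a scale of 1.0.
    scale = min(1.0, XGA_W / width, XGA_H / height)
    # Assumption: the image is centered, with black padding around it.
    pad_x = (XGA_W - round(width * scale)) // 2
    pad_y = (XGA_H - round(height * scale)) // 2
    return scale, pad_x, pad_y


def model_to_screen(x: int, y: int, width: int, height: int) -> tuple:
    """Hypothetical helper: map XGA coordinates from the model to real screen pixels."""
    scale, pad_x, pad_y = xga_layout(width, height)
    # Remove the padding first, then undo the scaling.
    screen_x = round((x - pad_x) / scale)
    screen_y = round((y - pad_y) / scale)
    # Assumption: points in the padding are clamped to the nearest screen edge.
    return min(max(screen_x, 0), width - 1), min(max(screen_y, 0), height - 1)


print(model_to_screen(512, 384, 1920, 1080))  # (960, 540)
```

Using a single scale factor for both axes keeps on-screen elements undistorted, at the cost of some unused canvas when the aspect ratio is not 4:3.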

## Development

```bash
./setup.sh  # configure venv, install development dependencies, and install pre-commit hooks
docker build . -t computer-use-demo:local  # manually build the docker image (optional)
export ANTHROPIC_API_KEY=%your_api_key%
docker run \
    -e ANTHROPIC_API_KEY=$ANTHROPIC_API_KEY \
    -v $(pwd)/computer_use_demo:/home/computeruse/computer_use_demo/ `# mount local python module for development` \
    -v $HOME/.anthropic:/home/computeruse/.anthropic \
    -p 5900:5900 \
    -p 8501:8501 \
    -p 6080:6080 \
    -p 8080:8080 \
    -it computer-use-demo:local  # can also use ghcr.io/anthropics/anthropic-quickstarts:computer-use-demo-latest
```

The `docker run` command above mounts the local `computer_use_demo` directory inside the container, so you can edit files from the host. Streamlit is already configured to reload automatically.
